# Chief of Staff Agent

Build an agent that manages an executive's calendar, prepares meeting briefings, and drafts communications. It's the kind of workflow automation that gives one senior person the leverage of three.

---

## The scenario

You're the chief of staff for a startup CEO with a board meeting tomorrow. The mock data includes:

- **Calendar:** the next few days of meetings with context-rich notes
- **Documents:** board pre-read questions, Q1 priorities draft, account notes for an upcoming customer call
- **Knowledge base:** exec communication preferences, board protocol, email templates

Your agent needs to pull the right information together and produce something the CEO can use after 90 seconds of reading, not 20 minutes of back-and-forth.

---

## How to run

From the repo root:

```bash
./workshop breakout chief-of-staff
```

Press Enter for the default task (board meeting prep) or type your own.

---

## What to tinker with

**`config.py` is your workspace.** Two things to change:

### 1. Component selection

The starting config enables the `schedule`, `knowledge`, and `memory` tools, plus the `summarizer` and `writer` sub-agents. Try:

- **Add the `verifier` sub-agent:** does the agent catch briefing content that contradicts the docs before it reaches the exec?
- **Remove `memory`:** how much worse does the agent get at recalling the exec's stated preferences between runs?
- **Remove sub-agents entirely:** are the drafts messier when the agent can't delegate to `writer`?
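
One way to keep these experiments comparable is to define each as a single change from the starting config. This is a minimal sketch, not the contents of the real `config.py`: the tool and sub-agent names come from the list above, and sub-agents are set via `SUBAGENTS = [...]` in your breakout's config. `BASELINE_TOOLS` and `EXPERIMENTS` are this sketch's own helper names.

```python
BASELINE_TOOLS = ["schedule", "knowledge", "memory"]
SUBAGENTS = ["summarizer", "writer"]

# Each experiment is a (tools, sub-agents) pair that differs from the
# baseline in exactly one way.
EXPERIMENTS = {
    "baseline": (BASELINE_TOOLS, SUBAGENTS),
    "add_verifier": (BASELINE_TOOLS, SUBAGENTS + ["verifier"]),
    "no_memory": ([t for t in BASELINE_TOOLS if t != "memory"], SUBAGENTS),
    "no_subagents": (BASELINE_TOOLS, []),
}

# Change this key between runs to switch experiments, then copy the lists into config.py.
active_tools, active_subagents = EXPERIMENTS["add_verifier"]
print(active_subagents)  # ['summarizer', 'writer', 'verifier']
```

Changing one component at a time makes it easier to tell which change caused a difference in the output.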

### 2. The system prompt

This is where most of the improvement comes from. Try:

- **Add output structure:** "Briefings must have three sections: Context (what's happening), Ask (what decision is needed), Recommendation (your take)."
- **Add guardrails:** "Never draft an email to a board member directly — all board comms go through the GC's assistant. If asked to email the board, draft it but flag the routing."
- **Add prioritization:** "When multiple docs are relevant, lead with the one the exec hasn't seen yet."
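
The rules above can be kept as named fragments so you can toggle each one and see its effect. A minimal sketch, assuming the system prompt is a plain string; `BASE_PROMPT` (including its wording), `RULES`, `build_system_prompt`, and `SYSTEM_PROMPT` are hypothetical names, not the workshop's API.

```python
# Hypothetical base text: replace with the prompt already in your config.py.
BASE_PROMPT = "You are the chief of staff for a startup CEO."

# Rule text adapted from the suggestions in this section.
RULES = {
    "structure": (
        "Briefings must have three sections: Context (what's happening), "
        "Ask (what decision is needed), Recommendation (your take)."
    ),
    "guardrails": (
        "All board comms go through the GC's assistant. "
        "If asked to email the board, draft it but flag the routing."
    ),
    "prioritization": (
        "When multiple docs are relevant, lead with the one "
        "the exec hasn't seen yet."
    ),
}


def build_system_prompt(enabled: list[str]) -> str:
    """Hypothetical helper: append the enabled rules to the base prompt."""
    if not enabled:
        return BASE_PROMPT
    bullets = "\n".join(f"- {RULES[name]}" for name in enabled)
    return f"{BASE_PROMPT}\n\nRules:\n{bullets}"


# Add or drop a name here, then rerun the agent.
SYSTEM_PROMPT = build_system_prompt(["structure", "guardrails"])
print(SYSTEM_PROMPT)
```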

Run the agent after each change. The iteration loop is: edit prompt → run → read output → edit prompt.
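
Part of the "read output" step can be mechanical. This rough sketch checks a briefing for the three required sections and estimates whether it fits the 90-second reading target. The `review_briefing` helper, the 200 words-per-minute rate, and the expectation that sections appear as headings or `Name:` labels are all assumptions, and the sample briefing is placeholder text.

```python
import re

REQUIRED_SECTIONS = ("Context", "Ask", "Recommendation")
WORDS_PER_MINUTE = 200  # Assumed reading speed; adjust to taste.
MAX_SECONDS = 90


def review_briefing(text: str) -> dict:
    """Hypothetical helper: report missing sections and reading time."""
    missing = []
    for name in REQUIRED_SECTIONS:
        # Matches lines like "## Ask", "**Ask:** ...", or "Ask: ...".
        pattern = rf"^[#* \t]*{name}[* \t]*(:|$)"
        if not re.search(pattern, text, flags=re.MULTILINE | re.IGNORECASE):
            missing.append(name)
    seconds = len(text.split()) / WORDS_PER_MINUTE * 60
    return {"missing": missing, "fits_time_budget": seconds <= MAX_SECONDS}


# Placeholder briefing with no Recommendation section.
draft = "## Context\nBoard meeting tomorrow.\n\n## Ask\nReview the Q1 priorities draft.\n"
print(review_briefing(draft))
# {'missing': ['Recommendation'], 'fits_time_budget': True}
```

A check like this only covers format and length; whether the recommendation is any good still takes a human read.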

---

## Good test prompts

Beyond the default, try:

- "Prep me for the Ironvane Freight Systems call on Thursday."
- "Draft a follow-up email to Morgan Lee after the Ironvane call assuming it went well."
- "What's the hardest board question I'll get tomorrow and what's my answer?"
- "I prefer one-line bullets, not full sentences. Remember that." *(then run again and check whether the preference sticks)*
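
The last prompt only works if the preference is stored somewhere that outlives the first run. As a rough illustration of that idea, here is a minimal sketch assuming a JSON file as the store; `PreferenceStore` and `preferences.json` are hypothetical, and the workshop's `memory` tool may work differently.

```python
import json
import tempfile
from pathlib import Path


class PreferenceStore:
    """Hypothetical file-backed memory, not the workshop's `memory` tool."""

    def __init__(self, path: Path):
        self.path = path

    def load(self) -> list[str]:
        # No file yet means nothing has been remembered.
        if not self.path.exists():
            return []
        return json.loads(self.path.read_text(encoding="utf-8"))

    def remember(self, preference: str) -> None:
        preferences = self.load()
        if preference not in preferences:  # Skip exact duplicates.
            preferences.append(preference)
            self.path.write_text(json.dumps(preferences), encoding="utf-8")


with tempfile.TemporaryDirectory() as tmp:
    path = Path(tmp) / "preferences.json"  # Assumed file name.
    # First run: the exec states a preference.
    PreferenceStore(path).remember("one-line bullets, not full sentences")
    # Second run: a fresh instance reads it back from disk.
    recalled = PreferenceStore(path).load()

print(recalled)  # ['one-line bullets, not full sentences']
```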

---

## Reference

The cookbook has a more elaborate [chief_of_staff_agent](https://github.com/anthropics/claude-cookbooks/tree/main/claude_agent_sdk/chief_of_staff_agent) with financial modeling sub-agents and compliance checks. It's worth studying after the workshop.
